---
title: Apple Foundation Models
url: https://platform.claude.com/docs/en/cli-sdks-libraries/libraries/apple-foundation-models
description: Use Claude on Apple platforms through the Foundation Models framework with the Claude for Foundation Models Swift package.
featureMetadata:
  status: beta
  supportedModels:
    - claude-fable-5-2
    - claude-mythos-5-2
    - claude-fable-5-1
    - claude-mythos-5-1
    - claude-fable-5
    - claude-mythos-5
    - claude-mythos-preview
    - claude-opus-5-6
    - claude-opus-5-5
    - claude-opus-5
    - claude-sonnet-5-6
    - claude-sonnet-5-5
    - claude-sonnet-5
    - claude-haiku-5-5
    - claude-haiku-4-5-20251001
    - claude-opus-4-8
    - claude-opus-4-7
    - claude-opus-4-6
    - claude-sonnet-4-6
    - claude-opus-4-5-20251101
  supportedPlatforms:
    Claude API: beta
---

[Claude for Foundation Models](https://github.com/anthropics/ClaudeForFoundationModels) is a Swift package that makes Claude available as a server-side language model in Apple’s [Foundation Models](https://developer.apple.com/documentation/foundationmodels) framework. The package conforms Claude to the framework’s `LanguageModel` protocol, so you drive it with the same `LanguageModelSession` API you use for Apple’s on-device model: `respond(to:)`, streaming, guided generation, and tool calling all work the same way.

Requests go directly from your app to the Claude API; Apple is not in the request path and does not see prompts or responses. Usage is billed to your Anthropic account at [standard API pricing](https://platform.claude.com/docs/en/about-claude/pricing), so your organization needs an available credit balance or an active billing method. Your app determines when to use Claude and when to use Apple’s on-device model: pass whichever model you want to each session.

<Note>
  **Beta.** This package targets the Foundation Models server-side language model API introduced in the OS 27 betas. APIs might change during the beta.
</Note>

<Info>
  Claude for Foundation Models is **not** a general-purpose Messages API client. Its public surface is the Foundation Models provider conformance plus the types that configure it and report on it, such as `ClaudeLanguageModel`, `ClaudeModel`, `AuthMode`, `ClaudeServerTool`, and `ClaudeServerToolActivity`. For direct access to the Messages API in another language, see the [Client SDKs](https://platform.claude.com/docs/en/cli-sdks-libraries/overview#client-sdks).
</Info>

## Requirements

* iOS 27, macOS 27, visionOS 27, or watchOS 27 (all in beta): the OS releases whose Foundation Models framework supports server-side language models
* Xcode 27 (beta)
* To ship: [App Attest, or a proxy on your own back end](https://platform.claude.com/docs/en/cli-sdks-libraries/libraries/apple-foundation-models#authentication)
* To develop without App Attest (for example, in the Simulator, where App Attest doesn’t work): a [Developer API key scoped to one workspace](https://platform.claude.com/docs/en/manage-claude/api-keys#scope) from the [Claude Console](https://platform.claude.com/)

## Install the package

Add the package to your `Package.swift`:

```swift
dependencies: [
  .package(url: "https://github.com/anthropics/ClaudeForFoundationModels.git", from: "0.1.0")
]
```

Alternatively, in Xcode, choose **File** > **Add Package Dependencies…** and enter the repository URL.

Then add `ClaudeForFoundationModels` to your target’s dependencies and import it alongside `FoundationModels`:

```swift
import FoundationModels
import ClaudeForFoundationModels
```
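For a package-based app, the two manifest changes might fit together as in this minimal sketch. The `MyApp` name is hypothetical, and the tools version, the deployment target, and the product name matching the module name are assumptions to check against your toolchain and the repository.

```swift
// swift-tools-version: 6.0
// Assumption: adjust the tools version above to match your Xcode 27 toolchain.
import PackageDescription

let package = Package(
  name: "MyApp", // Hypothetical package name.
  platforms: [.macOS("27.0")], // Assumption: a macOS-only target.
  dependencies: [
    .package(url: "https://github.com/anthropics/ClaudeForFoundationModels.git", from: "0.1.0")
  ],
  targets: [
    .executableTarget(
      name: "MyApp",
      dependencies: [
        // Assumption: the product name matches the module name.
        .product(name: "ClaudeForFoundationModels", package: "ClaudeForFoundationModels")
      ]
    )
  ]
)
```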

## Quick start

`ClaudeLanguageModel` is the entry point. Pass it to `LanguageModelSession` and use the session exactly as you would with any Foundation Models provider:

```swift
import FoundationModels
import ClaudeForFoundationModels

let model = ClaudeLanguageModel(
  name: .sonnet5,
  auth: .apiKey(ProcessInfo.processInfo.environment["ANTHROPIC_API_KEY"] ?? "")
)

let session = LanguageModelSession(model: model)
let response = try await session.respond(to: "Plan a 4-day trip to Buenos Aires.")
print(response.content)
```

The initializer also accepts `baseURL` (default `https://api.anthropic.com`), `timeout`, and `serverTools` (see [Server-side tools](https://platform.claude.com/docs/en/cli-sdks-libraries/libraries/apple-foundation-models#server-side-tools)).

For a complete working program, the repository includes [`Examples/ClaudeExample`](https://github.com/anthropics/ClaudeForFoundationModels/tree/main/Examples/ClaudeExample), a runnable command-line target that streams a chat turn to the terminal, with a `--search` flag that enables server-side web search for the turn. Running it requires a macOS 27 host.

## Choosing a model

Model identifiers are values of `ClaudeModel`. Use a compiled-in constant, or construct one with explicit capabilities for an ID that isn’t compiled in (see [Capabilities](https://platform.claude.com/docs/en/cli-sdks-libraries/libraries/apple-foundation-models#capabilities)):

```swift
// `auth` is one of the credentials described under Authentication.
let model = ClaudeLanguageModel(name: .opus5_5, auth: auth)
```

Constants mirror API model IDs (`.opus5` is `claude-opus-5`, and `.opus5_5` is `claude-opus-5-5`) and carry each model’s capabilities. New models ship as new constants in package releases. Check `ClaudeModel` in Xcode for the current list, and see the [Models overview](https://platform.claude.com/docs/en/models/overview) to compare models.

If you plan to ship with App Attest, see [Models and data retention](https://platform.claude.com/docs/en/manage-claude/app-attest#models-and-data-retention) before you choose a model.

### Capabilities

Each `ClaudeModel` declares what it accepts: sampling parameters, effort levels, adaptive thinking, structured output, and image input. The package uses these declarations to decide which request fields to send, because sending a field that a model rejects is a hard error. The compiled-in constants already carry the right capabilities. For an ID that isn’t compiled in, declare what the model accepts (there is deliberately no shorthand that guesses):

```swift
let model = ClaudeModel(
  id: "claude-experimental-x",
  capabilities: .init(samplingParams: false, effortLevels: [.low, .high])
)
ClaudeLanguageModel(name: model, auth: auth)
```
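To see why the declaration matters, the idea of gating request fields on capabilities can be sketched in plain Swift. This is not the package’s implementation: the types, the function, the field names, and the choice to omit an unsupported value are all assumptions made for illustration.

```swift
// Hypothetical stand-in for a model's declared capabilities.
struct DeclaredCapabilities {
  var samplingParams: Bool
  var effortLevels: Set<String>
}

/// Hypothetical helper: returns only the optional fields the model accepts.
func optionalFields(
  for capabilities: DeclaredCapabilities,
  temperature: Double?,
  effort: String?
) -> [String: String] {
  var fields: [String: String] = [:]
  // Include sampling parameters only if the model declares support for them.
  if capabilities.samplingParams, let temperature {
    fields["temperature"] = String(temperature)
  }
  // Include effort only if the requested level is in the declared set.
  if let effort, capabilities.effortLevels.contains(effort) {
    fields["effort"] = effort
  }
  return fields
}

let experimental = DeclaredCapabilities(samplingParams: false, effortLevels: ["low", "high"])
let fields = optionalFields(for: experimental, temperature: 0.7, effort: "high")
print(fields) // ["effort": "high"]
```

Under this model, over-declaring a capability lets a rejected field through, while under-declaring one withholds a setting the model could have used.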

### Effort

Pin a Claude [effort level](https://platform.claude.com/docs/en/build-with-claude/effort) for every request with `fixedEffort:`, which takes precedence over the framework’s per-request reasoning hints. The framework’s named reasoning levels stop at high. To request more effort for a single request instead, pass a custom reasoning level that names the Claude effort (`.custom("xhigh")` or `.custom("max")`), which maps directly to that level. When no effort is sent, the API uses the model’s default level, which differs by model (see [Effort levels](https://platform.claude.com/docs/en/build-with-claude/effort#effort-levels)). This example pins `xhigh` for every request:

```swift
let model = ClaudeLanguageModel(name: .opus5_5, auth: auth, fixedEffort: .xhigh)
```

The level must be one the model accepts. Each `ClaudeModel` declares which of the five levels (`low`, `medium`, `high`, `xhigh`, `max`) its model takes, if any: some models don’t accept effort at all.
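The order of precedence can be sketched as a small function. The `Effort` and `ReasoningHint` types and `effortToSend` are hypothetical, and the named hints follow the package’s documented mapping: `.light` to `low`, `.moderate` to `medium`, and `.deep` to `high`.

```swift
// Hypothetical types for illustration; not part of the package or the framework.
enum Effort: String { case low, medium, high, xhigh, max }
enum ReasoningHint { case light, moderate, deep, custom(String) }

/// Returns the effort to send, or nil to let the API use the model's default.
func effortToSend(fixed: Effort?, hint: ReasoningHint?) -> Effort? {
  // A pinned effort wins over any per-request hint.
  if let fixed { return fixed }
  switch hint {
  // Named hints map to low, medium, and high.
  case .light?: return .low
  case .moderate?: return .medium
  case .deep?: return .high
  // A custom hint names the Claude effort directly.
  case .custom(let name)?: return Effort(rawValue: name)
  case nil: return nil
  }
}

print(effortToSend(fixed: .xhigh, hint: .light)?.rawValue ?? "default")      // xhigh
print(effortToSend(fixed: nil, hint: .custom("max"))?.rawValue ?? "default") // max
print(effortToSend(fixed: nil, hint: nil)?.rawValue ?? "default")          // default
```

Because `fixedEffort:` wins, leave it unset on any model whose requests need different effort levels.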

### When to use Claude versus the on-device model

Apple’s on-device model is fast, private, and available offline, but it is sized for lightweight tasks. Escalate to Claude when you need larger context, frontier reasoning, or server-side tools such as web search and code execution. Because both use the same `LanguageModelSession` API, you can switch by swapping the `model:` argument.
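One way to route between the two models is to decide when you create each session. In this minimal sketch, `TaskNeeds`, `makeSession`, and the 8,000-character threshold are hypothetical; tune the criteria to your app.

```swift
import FoundationModels
import ClaudeForFoundationModels

// Hypothetical description of what a task requires.
struct TaskNeeds {
  var promptLength: Int
  var needsServerTools = false
  var needsDeepReasoning = false

  // Assumption: 8,000 characters is an arbitrary cutoff for a "large" prompt.
  var prefersClaude: Bool {
    promptLength > 8_000 || needsServerTools || needsDeepReasoning
  }
}

/// Hypothetical helper: picks a model, then returns an ordinary session.
func makeSession(for needs: TaskNeeds, claude: ClaudeLanguageModel) -> LanguageModelSession {
  let onDevice = SystemLanguageModel.default
  // Also use Claude when the on-device model isn't available on this device.
  if needs.prefersClaude || !onDevice.isAvailable {
    return LanguageModelSession(model: claude)
  }
  return LanguageModelSession(model: onDevice)
}
```

Callers receive a `LanguageModelSession` either way, so the code that sends prompts doesn’t change.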

## Authentication

Set the credential with the `auth:` parameter. Use `.appAttest` to ship without a back end, `.proxied` to route requests through your own back end, or `.apiKey` to iterate during development.

### App Attest

Each installation of your app uses Apple’s [App Attest](https://developer.apple.com/documentation/devicecheck/establishing-your-app-s-integrity) service to prove that it is a genuine, unmodified build of the app you registered. Anthropic then issues the device a short-lived access token that bills usage to your workspace. The app ships no API key, and there is no proxy for you to operate.

App Attest authentication is available only when your app sends its requests to the Claude API at `api.anthropic.com`.

To ship without running a back end, use `.appAttest`:

```swift
let model = ClaudeLanguageModel(
  name: .sonnet5,
  auth: .appAttest(clientID: "clid_...")
)
```

App Attest requires a physical device. The Simulator and hardware without a Secure Enclave can’t perform it. Use `.apiKey` while iterating in the Simulator and `.appAttest` when running on a device.
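A compile-time check can make that switch for you. This is a minimal sketch: `makeClaudeModel` is a hypothetical helper, and it assumes you set `ANTHROPIC_API_KEY` as an environment variable in your Xcode scheme.

```swift
import Foundation
import ClaudeForFoundationModels

/// Hypothetical helper: chooses the credential at compile time.
func makeClaudeModel() -> ClaudeLanguageModel {
  #if targetEnvironment(simulator)
  // Simulator builds: read a development key from the scheme's environment.
  let key = ProcessInfo.processInfo.environment["ANTHROPIC_API_KEY"] ?? ""
  return ClaudeLanguageModel(name: .sonnet5, auth: .apiKey(key))
  #else
  // Device builds: attest the app. Replace the placeholder with your client ID.
  return ClaudeLanguageModel(name: .sonnet5, auth: .appAttest(clientID: "clid_..."))
  #endif
}
```

The `.apiKey` branch is compiled out of device builds, so it can’t end up in a release.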

To set up App Attest, you need your Apple Developer Team ID and the admin role in your Claude Console organization. Configure your Xcode project and register your app in the [Claude Console](https://platform.claude.com/):

1. In Xcode, add the **App Attest** capability to your app target under **Signing & Capabilities**.
2. In the Claude Console, go to the [App integrations](https://platform.claude.com/keys/app-integrations) page (`platform.claude.com/keys/app-integrations`) and click **Create app integration**.
3. Enter a name. From the **Workspace** dropdown menu, select the workspace to bill for the app’s usage. App Attest doesn’t work in a workspace with [Anthropic Human Review](https://platform.claude.com/docs/en/manage-claude/enterprise-frontier-safeguards/human-review-and-access-transparency#turn-off-anthropic-human-review) turned off. Each app integration belongs to one workspace, which you can’t change later.
4. Enter your Apple Developer Team ID and one or more bundle IDs (up to 32), then click **Create app integration**.
5. Copy the client ID (`clid_...`) from the integration’s **Overview** tab.
6. In your app, pass the client ID to [`.appAttest(clientID:)`](https://platform.claude.com/docs/en/cli-sdks-libraries/libraries/apple-foundation-models#app-attest-production).

The first time your app uses Claude on a device, the app requests a challenge from Anthropic, attests the device with Apple’s `DCAppAttestService`, and exchanges the verified attestation for an access token. The Claude for Foundation Models package runs this flow automatically and requests new tokens as they expire; there is no attestation code for you to write.

Tokens are scoped to your workspace, expire after 1 hour, and can only [send messages](https://platform.claude.com/docs/en/api/messages/create) and [count tokens](https://platform.claude.com/docs/en/api/messages/count_tokens). They carry no end-user identity: App Attest identifies your app, not the person using it, so handle any per-user logic in your app.

To stop a compromised or retired app, revoke its integration. Revocation is permanent and covers every bundle ID in the integration: outstanding tokens stop working, and devices can no longer request new ones. To revoke an integration:

1. In the Claude Console, go to the [App integrations](https://platform.claude.com/keys/app-integrations) page (`platform.claude.com/keys/app-integrations`).
2. Find the integration. The list covers every workspace in your organization, and the **Workspace** column shows which one each integration belongs to. To narrow the list to one workspace, select it in the **Workspace** filter.
3. At the end of the integration’s row, open the **More actions** menu (three dots) and select **Revoke**, then confirm.

To restore access, create a new app integration and update your app to use its client ID.

### Proxy (production)

To ship with your own back end, route requests through it with `.proxied`. The proxy at `baseURL` adds the Claude API credential server-side, so the app ships no key. The `headers` you provide are sent on every request so your proxy can authorize the caller; pass `[:]` if your proxy needs no headers:

```swift
let model = ClaudeLanguageModel(
  name: .sonnet5,
  auth: .proxied(headers: ["X-App-Token": "..."]),
  baseURL: URL(string: "https://api.example.com/claude")!
)
```

Your proxy receives standard [Messages API](https://platform.claude.com/docs/en/api/messages/create) requests, attaches a [Workload Identity Federation](https://platform.claude.com/docs/en/manage-claude/workload-identity-federation) access token or a Developer API key as `Authorization: Bearer <credential>`, and forwards the requests to `https://api.anthropic.com`.
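The core of such a proxy is a request rewrite, sketched here independently of any server framework. `IncomingRequest`, `upstreamRequest`, and `isAuthorized` are hypothetical, and the `/claude/v1/messages` path and the set of forwarded headers are assumptions to verify against the traffic your proxy receives.

```swift
import Foundation
#if canImport(FoundationNetworking)
import FoundationNetworking // URLRequest lives here on Linux.
#endif

// Hypothetical request type; header names are assumed to be lowercased.
struct IncomingRequest {
  var path: String
  var headers: [String: String]
  var body: Data
}

/// Returns the request to send upstream, or nil if the caller is rejected.
func upstreamRequest(
  for incoming: IncomingRequest,
  credential: String,
  isAuthorized: (String) -> Bool
) -> URLRequest? {
  // Assumption: the app's baseURL path is /claude, followed by /v1/messages.
  guard incoming.path == "/claude/v1/messages",
        let token = incoming.headers["x-app-token"],
        isAuthorized(token)
  else { return nil }

  var request = URLRequest(url: URL(string: "https://api.anthropic.com/v1/messages")!)
  request.httpMethod = "POST"
  request.httpBody = incoming.body
  // Copy an allowlist of headers so the app's own token never leaves the proxy.
  for (name, value) in incoming.headers
  where name.hasPrefix("anthropic-") || name == "content-type" || name == "accept" {
    request.setValue(value, forHTTPHeaderField: name)
  }
  request.setValue("Bearer \(credential)", forHTTPHeaderField: "Authorization")
  return request
}
```

Relay the upstream response as it arrives rather than buffering it, so streamed responses still reach the app incrementally.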

### Developer API key (development)

<Warning>
  Anyone can extract the key from a shipped app and make requests billed to your account. Use `.apiKey` only in development, and switch to App Attest or a proxy before release.
</Warning>

Pass a [Developer API key scoped to one workspace](https://platform.claude.com/docs/en/manage-claude/api-keys#scope):

```swift
let model = ClaudeLanguageModel(name: .sonnet5, auth: .apiKey("YOUR_API_KEY"))
```

## Streaming

`streamResponse(to:)` returns the response incrementally. Each element is a cumulative snapshot of the response so far, not a delta:

```swift
let stream = session.streamResponse(to: "Summarize today's top science stories.")
for try await partial in stream {
  print(partial.content)
}
```
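Printing every snapshot repeats the earlier text. For append-only output such as a terminal, you can compute the new portion yourself. In this sketch, `SnapshotDiffer` is a hypothetical helper, the sample snapshots stand in for `partial.content`, and each snapshot is assumed to extend the previous one.

```swift
/// Hypothetical helper: turns cumulative snapshots into newly added text.
struct SnapshotDiffer {
  private var previous = ""

  mutating func newText(in snapshot: String) -> String {
    defer { previous = snapshot }
    // Compare Unicode scalars so a character split across snapshots isn't lost.
    let old = previous.unicodeScalars
    let new = snapshot.unicodeScalars
    // If the snapshot doesn't extend the previous one, return it whole.
    guard new.starts(with: old) else { return snapshot }
    return String(new.dropFirst(old.count))
  }
}

var differ = SnapshotDiffer()
var pieces: [String] = []
for snapshot in ["Today", "Today in", "Today in science"] {
  pieces.append(differ.newText(in: snapshot))
}
print(pieces) // ["Today", " in", " science"]
```

Inside the stream loop, call `print(differ.newText(in: partial.content), terminator: "")`. A UI that replaces its text on each update can assign the snapshot directly and skip this step.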

## Structured output

Annotate a type with `@Generable` and request it with `generating:`. The model returns a value of that type through [structured outputs](https://platform.claude.com/docs/en/build-with-claude/structured-outputs):

```swift
@Generable
struct Trip {
  @Guide(description: "Destination city") var destination: String
  @Guide(description: "Length in days") var days: Int
}

let response = try await session.respond(to: "Plan a trip to Tokyo.", generating: Trip.self)
print(response.content.destination)
```

Structured output requires a model whose capabilities include it (all compiled-in constants do). If the chosen model does not, the package throws `LanguageModelError.unsupportedGenerationGuide` rather than silently degrading.
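If your app accepts custom model IDs, you might handle that error explicitly. This is a minimal sketch: `TripResult`, `planTrip`, and the decision to retry as plain text are hypothetical choices, not package behavior.

```swift
import FoundationModels

@Generable
struct Trip {
  @Guide(description: "Destination city") var destination: String
  @Guide(description: "Length in days") var days: Int
}

// Hypothetical result type that makes the fallback visible to callers.
enum TripResult {
  case structured(Trip)
  case plainText(String)
}

func planTrip(_ prompt: String, session: LanguageModelSession) async throws -> TripResult {
  do {
    let response = try await session.respond(to: prompt, generating: Trip.self)
    return .structured(response.content)
  } catch let error as LanguageModelError {
    // Rethrow anything other than missing structured-output support.
    guard case .unsupportedGenerationGuide = error else { throw error }
    let response = try await session.respond(to: prompt)
    return .plainText(response.content)
  }
}
```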

## Tool use

### Client-side tools

The framework’s `tools:` array works unchanged. Conform your types to `Tool`, pass them to `LanguageModelSession`, and the framework runs them on the device when Claude calls them. See [Tool use with Claude](https://platform.claude.com/docs/en/agents-and-tools/tool-use/overview).

```swift
let session = LanguageModelSession(model: model, tools: [FindRestaurantsTool()])
```
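`FindRestaurantsTool` is your own type. A minimal sketch of it might look like the following, assuming the `Tool` protocol keeps its OS 26 shape; the tool name, the `city` argument, and the hard-coded listings are hypothetical placeholders for a real data source.

```swift
import FoundationModels

struct FindRestaurantsTool: Tool {
  // Claude reads the name and description to decide when to call the tool.
  let name = "findRestaurants" // Hypothetical name.
  let description = "Finds restaurants in a given city."

  @Generable
  struct Arguments {
    @Guide(description: "The city to search in") var city: String
  }

  // Hypothetical sample data; replace with a database or network lookup.
  private let listings = ["tokyo": ["Example Sushi", "Example Ramen"]]

  // Runs on the device; the returned text goes back to the model.
  func call(arguments: Arguments) async throws -> String {
    guard let matches = listings[arguments.city.lowercased()] else {
      return "No restaurants found in \(arguments.city)."
    }
    return matches.joined(separator: ", ")
  }
}
```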

### Server-side tools

[Server tools](https://platform.claude.com/docs/en/agents-and-tools/tool-use/server-tools) (web search, web fetch, and code execution) run on Anthropic’s infrastructure within a single round trip, with nothing for the framework to call on the device. Configure them for each model with `serverTools:`:

```swift
let model = ClaudeLanguageModel(
  name: .sonnet5,
  auth: auth,
  serverTools: [
    .webSearch(maxUses: 5),
    .codeExecution,
  ]
)
```

`.webSearch` and `.webFetch` accept an optional `domains` filter, either `.allowing([...])` or `.blocking([...])`, and an optional `maxUses`.
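For example, you might restrict search to a few sites and keep fetch away from another. The domains are placeholders.

```swift
import ClaudeForFoundationModels

let filteredModel = ClaudeLanguageModel(
  name: .sonnet5,
  auth: .appAttest(clientID: "clid_..."),
  serverTools: [
    // Domains are placeholders.
    .webSearch(domains: .allowing(["example.com", "example.org"])),
    .webFetch(domains: .blocking(["example.net"])),
  ]
)
```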

<Note>
  `serverTools` is configured on `ClaudeLanguageModel` rather than on `LanguageModelSession` because the session type is Apple’s. To use different server-tool sets for each conversation, construct multiple `ClaudeLanguageModel` instances.
</Note>

`session.transcript.claudeServerToolActivities` lists every server tool call in the conversation as a `ClaudeServerToolActivity`. An activity’s `content` describes the call, such as a web search’s `query` and, once they arrive, its search results.
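For instance, a conversation-level summary of searches could be collected as in this minimal sketch. The `searchQueries` helper is hypothetical.

```swift
import FoundationModels
import ClaudeForFoundationModels

/// Hypothetical helper: returns every web search query in the conversation.
func searchQueries(in transcript: Transcript) -> [String] {
  var queries: [String] = []
  for activity in transcript.claudeServerToolActivities {
    // Skip web fetch and code execution activities.
    if case .webSearch(let search) = activity.content {
      queries.append("\(search.query)")
    }
  }
  return queries
}
```

Call it with `searchQueries(in: session.transcript)` after a response completes.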

To show each call where it happened in a response, read the transcript’s response entries. In a `Transcript.Response` entry, each server tool call is an empty text segment. Pass each of the entry’s segments to its `claudeServerToolActivity(for:)` method, which returns a `ClaudeServerToolActivity` for a server tool call and `nil` for any other segment:

```swift
for case .response(let entry) in session.transcript {
  for segment in entry.segments {
    if let activity = entry.claudeServerToolActivity(for: segment) {
      if case .webSearch(let search) = activity.content { print("Searched for \(search.query)") }
    } else if case .text(let text) = segment {
      print(text.content)
    }
  }
}
```

If the model also calls one of your client-side tools in that turn, a server tool’s result can arrive in a later response. `claudeServerToolActivity(for:)` then returns the call with no `outcome`, and only `claudeServerToolActivities` pairs the call with its result.

## Images

Models whose capabilities include image input declare the framework’s vision capability. Pass image content through the framework’s standard session API; the package converts it to the Claude API’s image format. See [Vision](https://platform.claude.com/docs/en/build-with-claude/vision) for image requirements.

## Error handling

The package maps some Claude API errors onto Apple’s `LanguageModelError` cases:

* Rate limit errors (HTTP 429) and overloaded errors (HTTP 529) surface as `.rateLimited`.
* A request past the configured timeout surfaces as `.timeout`.
* A request over the API’s size limit (HTTP 413), or an invalid request whose error message contains the word `context`, surfaces as `.contextSizeExceeded`. The usual error for a prompt that’s too long doesn’t match either condition, so it surfaces as one of the other API errors described in the next paragraph.

An authentication failure surfaces as `ClaudeError.missingCredential`, or as `ClaudeError.attestationFailed` when you use App Attest. Other API errors, such as an invalid request or a permission error, reach your app as an error type that the package doesn’t make public. Catch them with a general `catch`, and read `localizedDescription` for the API’s error message. Match on the error type to decide how your app responds:

```swift
do {
  let response = try await session.respond(to: prompt)
  print(response.content)
} catch ClaudeError.missingCredential {
  // Prompt for a Developer API key.
} catch let error as LanguageModelError {
  // Framework-shaped errors (rate limits, timeouts, guardrails, `.contextSizeExceeded`, decoding).
} catch {
  // Other `ClaudeError` cases, other API errors, and transport errors.
}
```

A common pattern is to catch `.rateLimited` and then fall back to `SystemLanguageModel` for that turn, queue the request, or show a retry control.
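The fallback option can be sketched as follows. `respondWithFallback` is a hypothetical helper, and it assumes the prompt makes sense on its own, because the fallback session starts without the conversation history.

```swift
import FoundationModels

/// Hypothetical helper: tries Claude first, then the on-device model if rate limited.
func respondWithFallback(to prompt: String, claudeSession: LanguageModelSession) async throws -> String {
  do {
    return try await claudeSession.respond(to: prompt).content
  } catch let error as LanguageModelError {
    let onDevice = SystemLanguageModel.default
    // Fall back only for rate limits, and only if the on-device model can run.
    guard case .rateLimited = error, onDevice.isAvailable else { throw error }
    // Assumption: a fresh session with no prior turns is acceptable for this prompt.
    let fallback = LanguageModelSession(model: onDevice)
    return try await fallback.respond(to: prompt).content
  }
}
```

The fallback turn isn’t recorded in the Claude session’s transcript, so track it separately if later turns depend on it.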

## Feature support

The package surfaces the Messages API capabilities that the Foundation Models provider protocol can express. Features with no representation in Apple’s protocol are not available through it, including:

* Prompt caching controls (the package applies prompt caching automatically; cache TTL and breakpoint placement are not configurable)
* Stop sequences
* Batch processing
* Files API
* Token counting
* Beta headers

## Additional resources

| Reference | Covers |
| ----- | ----- |
| [Apple Foundation Models documentation](https://developer.apple.com/documentation/foundationmodels) | `LanguageModelSession`, `@Generable`, `Transcript`, `Tool`, and the rest of the framework surface |
| [`ClaudeForFoundationModels` on GitHub](https://github.com/anthropics/ClaudeForFoundationModels) | Source, the runnable example, and the issue tracker |
| [Claude API reference](https://platform.claude.com/docs/en/api/overview) | The underlying Messages API |

The package is licensed under Apache 2.0. Bug reports are welcome through GitHub issues. External pull requests are not being accepted during the beta period.

## Availability

Support for Apple Foundation Models is in beta on every Claude model.

### API support

#### Claude API

| API | Status | Models |
| ----- | ----- | ----- |
| [Messages API](https://platform.claude.com/docs/en/build-with-claude/working-with-messages) | Beta | [All models](https://platform.claude.com/docs/en/models/overview) |