---
title: OpenAI SDK compatibility
url: https://platform.claude.com/docs/en/cli-sdks-libraries/libraries/openai-sdk
description: Anthropic provides a compatibility layer that lets you use the OpenAI SDK to test the Claude API. With a few code changes, you can evaluate Anthropic model capabilities.
featureMetadata:
  status: stable
  supportedModels:
    - claude-fable-5-2
    - claude-mythos-5-2
    - claude-fable-5-1
    - claude-mythos-5-1
    - claude-fable-5
    - claude-mythos-5
    - claude-mythos-preview
    - claude-opus-5-6
    - claude-opus-5-5
    - claude-opus-5
    - claude-sonnet-5-6
    - claude-sonnet-5-5
    - claude-sonnet-5
    - claude-haiku-5-5
    - claude-haiku-4-5-20251001
    - claude-opus-4-8
    - claude-opus-4-7
    - claude-opus-4-6
    - claude-sonnet-4-6
    - claude-opus-4-5-20251101
  supportedPlatforms:
    Claude API: stable
---

<Note>
  This compatibility layer is intended primarily for testing and comparing model capabilities. It is not considered a long-term or production-ready solution for most use cases. Although it is intended to remain fully functional and free of breaking changes, the priority is the reliability and effectiveness of the [Claude API](https://platform.claude.com/docs/en/api/overview).

  For more information on known compatibility limitations, see [Important OpenAI compatibility limitations](https://platform.claude.com/docs/en/cli-sdks-libraries/libraries/openai-sdk#important-openai-compatibility-limitations).

  If you encounter any issues with the OpenAI SDK compatibility feature, share your feedback through this [compatibility feedback form](https://forms.gle/oQV4McQNiuuNbz9n8).
</Note>

<Tip>
  For the best experience and access to the full Claude API feature set ([PDF processing](https://platform.claude.com/docs/en/build-with-claude/pdf-support), [citations](https://platform.claude.com/docs/en/build-with-claude/citations), [thinking](https://platform.claude.com/docs/en/build-with-claude/thinking), and [prompt caching](https://platform.claude.com/docs/en/build-with-claude/prompt-caching)), use the native [Claude API](https://platform.claude.com/docs/en/api/overview).
</Tip>

## Getting started with the OpenAI SDK

To use the OpenAI SDK compatibility feature, you need to:

1. Use an official OpenAI SDK.

2. Change the following:

   * Update your base URL to point to the Claude API.
   * Replace your OpenAI key with a [Developer API key](https://platform.claude.com/keys/api-keys) from the Claude Console.
   * If your key is a [personal or service account key](https://platform.claude.com/docs/en/manage-claude/api-keys#key-types) scoped to the organization, also send the `anthropic-workspace-id` header on every request. For example, set it as a default header on the client. See [Select a workspace](https://platform.claude.com/docs/en/manage-claude/api-keys#select-a-workspace) on the Developer API keys page.
   * Update your model name to use a [Claude model](https://platform.claude.com/docs/en/models/overview).

3. Review the following sections to see which features are supported.
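
The client changes in step 2 can be sketched as a small Python helper that adds the workspace header only when you supply a workspace ID. The `client_options` function is a hypothetical name used for illustration.

```python
import os


def client_options(workspace_id=None):
    """Hypothetical helper: build keyword arguments for openai.OpenAI()."""
    options = {
        "api_key": os.environ.get("ANTHROPIC_API_KEY"),  # Your Developer API key
        "base_url": "https://api.anthropic.com/v1/",  # the Claude API endpoint
    }
    if workspace_id:
        # Default headers are sent on every request the client makes.
        options["default_headers"] = {"anthropic-workspace-id": workspace_id}
    return options


options = client_options(os.environ.get("ANTHROPIC_WORKSPACE_ID"))
```

Pass the result to the client constructor with `OpenAI(**options)`.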

### Quick start example

<CodeGroup exclude="shell, php">
  ```python Python
  import os

  from openai import OpenAI

  client = OpenAI(
      api_key=os.environ.get("ANTHROPIC_API_KEY"),  # Your Developer API key
      base_url="https://api.anthropic.com/v1/",  # the Claude API endpoint
  )

  response = client.chat.completions.create(
      model="claude-opus-5-6",  # Claude model name
      messages=[
          {"role": "system", "content": "You are a helpful assistant."},
          {"role": "user", "content": "Who are you?"},
      ],
  )

  print(response.choices[0].message.content)
  ```

  ```typescript TypeScript
  import OpenAI from "openai";

  const openai = new OpenAI({
    apiKey: process.env.ANTHROPIC_API_KEY, // Your Developer API key
    baseURL: "https://api.anthropic.com/v1/" // Claude API endpoint
  });

  const response = await openai.chat.completions.create({
    messages: [
      { role: "system", content: "You are a helpful assistant." },
      { role: "user", content: "Who are you?" }
    ],
    model: "claude-opus-5-6" // Claude model name
  });

  console.log(response.choices[0].message.content);
  ```

  ```csharp C#
  using System.ClientModel;
  using OpenAI;
  using OpenAI.Chat;

  ChatClient chatClient = new(
      model: "claude-opus-5-6", // Claude model name
      credential: new ApiKeyCredential(
          Environment.GetEnvironmentVariable("ANTHROPIC_API_KEY")), // Your Developer API key
      options: new OpenAIClientOptions()
      {
          Endpoint = new Uri("https://api.anthropic.com/v1/") // the Claude API endpoint
      });

  ChatCompletion completion = chatClient.CompleteChat(
      new SystemChatMessage("You are a helpful assistant."),
      new UserChatMessage("Who are you?"));

  Console.WriteLine(completion.Content[0].Text);
  ```

  ```go Go
  package main

  import (
  	"context"
  	"fmt"
  	"os"

  	"github.com/openai/openai-go/v3"
  	"github.com/openai/openai-go/v3/option"
  )

  func main() {
  	client := openai.NewClient(
  		option.WithAPIKey(os.Getenv("ANTHROPIC_API_KEY")),   // Your Developer API key
  		option.WithBaseURL("https://api.anthropic.com/v1/"), // the Claude API endpoint
  	)

  	response, err := client.Chat.Completions.New(context.Background(), openai.ChatCompletionNewParams{
  		Model: "claude-opus-5-6", // Claude model name
  		Messages: []openai.ChatCompletionMessageParamUnion{
  			openai.SystemMessage("You are a helpful assistant."),
  			openai.UserMessage("Who are you?"),
  		},
  	})
  	if err != nil {
  		panic(err)
  	}

  	fmt.Println(response.Choices[0].Message.Content)
  }
  ```

  ```java Java
  import com.openai.client.OpenAIClient;
  import com.openai.client.okhttp.OpenAIOkHttpClient;
  import com.openai.models.chat.completions.ChatCompletion;
  import com.openai.models.chat.completions.ChatCompletionCreateParams;

  // Compact source file syntax and IO.println require Java 25 or later
  void main() {
      OpenAIClient client = OpenAIOkHttpClient.builder()
          .apiKey(System.getenv("ANTHROPIC_API_KEY")) // Your Developer API key
          .baseUrl("https://api.anthropic.com/v1/") // the Claude API endpoint
          .build();

      ChatCompletionCreateParams params = ChatCompletionCreateParams.builder()
          .model("claude-opus-5-6") // Claude model name
          .addSystemMessage("You are a helpful assistant.")
          .addUserMessage("Who are you?")
          .build();

      ChatCompletion completion = client.chat().completions().create(params);
      IO.println(completion.choices().get(0).message().content().orElse(""));
  }
  ```

  <CodeGroupItem language="PHP">
    OpenAI has no official PHP SDK. To use Claude from PHP, use the Anthropic [PHP SDK](https://platform.claude.com/docs/en/cli-sdks-libraries/sdks/php) instead.
  </CodeGroupItem>

  ```ruby Ruby
  require "openai"

  openai = OpenAI::Client.new(
    api_key: ENV["ANTHROPIC_API_KEY"], # Your Developer API key
    base_url: "https://api.anthropic.com/v1/" # the Claude API endpoint
  )

  response = openai.chat.completions.create(
    model: "claude-opus-5-6", # Claude model name
    messages: [
      {role: "system", content: "You are a helpful assistant."},
      {role: "user", content: "Who are you?"}
    ]
  )

  puts response.choices.first.message.content
  ```
</CodeGroup>

## Important OpenAI compatibility limitations

### API behavior

These are the most significant differences from the OpenAI API:

* The Responses API (`POST /v1/responses`) is not supported. Use Chat Completions (`POST /v1/chat/completions`).
* The `strict` parameter for function calling is ignored, so tool call arguments are not guaranteed to follow the supplied schema. For schema enforcement, use the native [Claude API with structured outputs](https://platform.claude.com/docs/en/build-with-claude/structured-outputs).
* `response_format` accepts only `json_schema` with `strict: true`. A request that sets `json_object` or `text` returns a 400 error.
* If a request with `response_format` ends with `finish_reason: "length"`, the JSON can be truncated or missing. Discard the response, and send the request again with a higher `max_tokens` or `max_completion_tokens`. If the retry ends the same way, stop resending, and check that your prompt and your schema ask for the same keys and values. On models later than Claude 5.5, `finish_reason: "length"` can also mean that the response doesn’t match your schema. To learn more, see [Troubleshooting structured outputs](https://platform.claude.com/docs/en/build-with-claude/structured-outputs/troubleshooting#schema-enforcement-failed).
* Except on [Claude 5.5 and earlier models](https://platform.claude.com/docs/en/build-with-claude/structured-outputs/earlier-models#schema-rules), a `response_format` schema can’t have a [keyword that isn’t part of JSON Schema](https://platform.claude.com/docs/en/build-with-claude/structured-outputs/schema-rules#schema-keywords), such as a custom `x-order`. Such a request returns a 400 error. `nullable` is the exception: this layer accepts it on strings, numbers, booleans, arrays, and enums. `nullable` returns a 400 error on objects, next to `anyOf`, `allOf`, or `$ref`, and inside `allOf`.
* On Claude 4.7 and later models and Claude Mythos Preview, a `temperature` below 1 or a `top_p` other than `0.99` returns a 400 error. Omit both fields.
* On [some models](https://platform.claude.com/docs/en/agents-and-tools/tool-use/define-tools#forcing-tool-use), a `tool_choice` that forces a tool call (`"required"` or a named function) returns a 400 error. Use `"auto"` instead.
* `reasoning_effort` is ignored. For how thinking works through the compatibility layer, see [Thinking support](https://platform.claude.com/docs/en/cli-sdks-libraries/libraries/openai-sdk#thinking-support).
* Audio and file inputs are not supported. A request that includes an `input_audio` or `file` content part returns a 400 error.
* Prompt caching is not supported. To use prompt caching, use the native [Claude API](https://platform.claude.com/docs/en/api/overview).
* System and developer messages are hoisted and concatenated into the top-level `system` field, no matter where they appear in the conversation. To add system instructions partway through a conversation, use [mid-conversation system messages](https://platform.claude.com/docs/en/build-with-claude/mid-conversation-system-messages) in the native Claude API.
* Depending on the model, text generated for a request that sets `temperature` or `top_p` to a value other than the Claude API’s default might not carry the [text watermark](https://platform.claude.com/docs/en/build-with-claude/text-watermark#sampling-settings). If you rely on the watermark, omit both parameters.
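
The `response_format` guidance in this list can be sketched as a request that retries once with a higher token limit and then stops. This sketch assumes `client` is an OpenAI SDK client configured for the Claude API. The `request_json` helper, the `city` schema, and the token limits are hypothetical.

```python
import json

# Hypothetical schema. Only json_schema with strict set to true is accepted.
RESPONSE_FORMAT = {
    "type": "json_schema",
    "json_schema": {
        "name": "city",
        "strict": True,
        "schema": {
            "type": "object",
            "properties": {
                "name": {"type": "string"},
                "country": {"type": "string"},
            },
            "required": ["name", "country"],
            "additionalProperties": False,
        },
    },
}


def request_json(client, model, messages, token_limits=(1024, 4096)):
    """Hypothetical helper: one attempt per token limit (example values)."""
    for limit in token_limits:
        response = client.chat.completions.create(
            model=model,
            messages=messages,
            response_format=RESPONSE_FORMAT,
            max_completion_tokens=limit,
        )
        choice = response.choices[0]
        if choice.finish_reason != "length":
            return json.loads(choice.message.content)
        # "length" means the JSON may be truncated or missing, so discard it.
    raise RuntimeError("Still ended with 'length'; compare the prompt and schema.")
```

Raising an error after the second attempt avoids paying for retries that a larger limit is unlikely to fix.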

Most other unsupported fields are ignored without an error. [Request fields](https://platform.claude.com/docs/en/cli-sdks-libraries/libraries/openai-sdk#request-fields) describes how each field behaves.
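
Because `nullable` is accepted only in some positions, you might check a schema locally before sending it. The following is a minimal sketch with a hypothetical `nullable_problems` helper. It walks only `properties`, `$defs`, `items`, `anyOf`, and `allOf`.

```python
def nullable_problems(schema, path="$", inside_all_of=False):
    """Hypothetical helper: list the places where `nullable` is not accepted."""
    if not isinstance(schema, dict):
        return []  # Skip missing or boolean subschemas.

    problems = []
    if "nullable" in schema:
        if schema.get("type") == "object":
            problems.append(f"{path}: nullable on an object")
        for keyword in ("anyOf", "allOf", "$ref"):
            if keyword in schema:
                problems.append(f"{path}: nullable next to {keyword}")
        if inside_all_of:
            problems.append(f"{path}: nullable inside allOf")

    for container in ("properties", "$defs"):
        for name, child in schema.get(container, {}).items():
            child_path = f"{path}.{container}.{name}"
            problems += nullable_problems(child, child_path, inside_all_of)
    problems += nullable_problems(schema.get("items"), f"{path}.items", inside_all_of)
    for keyword in ("anyOf", "allOf"):
        # `nullable` returns a 400 error inside allOf.
        nested = inside_all_of or keyword == "allOf"
        for index, child in enumerate(schema.get(keyword, [])):
            problems += nullable_problems(child, f"{path}.{keyword}[{index}]", nested)
    return problems


example_schema = {
    "type": "object",
    "properties": {
        "nickname": {"type": "string", "nullable": True},  # accepted
        "address": {"type": "object", "nullable": True},  # rejected
    },
}
print(nullable_problems(example_schema))
# ['$.properties.address: nullable on an object']
```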

### Output quality considerations

If you’ve refined your prompt extensively against OpenAI models, it’s likely tuned to those models specifically. Consider reworking it for Claude using the [Prompting best practices](https://platform.claude.com/docs/en/build-with-claude/prompt-engineering/claude-prompting-best-practices) guide.

### System / developer message hoisting

Most OpenAI SDK inputs map directly to Claude API parameters, but system and developer messages are handled differently. The OpenAI API accepts these messages anywhere in a chat conversation. The compatibility layer collects all system and developer messages and joins them with a single newline (`\n`) between each. It then supplies the resulting string as the top-level `system` field, ahead of every message.
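
To preview what Claude receives, you can approximate the hoisting step locally. This sketch is not the compatibility layer's actual code. The `hoist_system_messages` helper is hypothetical, and it assumes string content and that messages are joined in their original order.

```python
SYSTEM_ROLES = ("system", "developer")


def hoist_system_messages(messages):
    """Hypothetical helper: return (system string, remaining messages)."""
    # Assumption: content is a string and the original order is preserved.
    system_parts = [m["content"] for m in messages if m["role"] in SYSTEM_ROLES]
    remaining = [m for m in messages if m["role"] not in SYSTEM_ROLES]
    return "\n".join(system_parts), remaining


system, remaining = hoist_system_messages(
    [
        {"role": "system", "content": "Be concise."},
        {"role": "user", "content": "Who are you?"},
        {"role": "assistant", "content": "I'm Claude."},
        {"role": "developer", "content": "Answer in French."},
        {"role": "user", "content": "What can you do?"},
    ]
)
print(repr(system))  # 'Be concise.\nAnswer in French.'
```

The developer message loses its position, so an instruction meant for a later turn appears to apply from the start of the conversation.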

### Thinking support

How you use [thinking](https://platform.claude.com/docs/en/build-with-claude/thinking) depends on the model:

* **Claude 5 and later models and Claude Mythos Preview:** Omit the `thinking` field. Thinking is on by default.
* **Other models:** Set `thinking` to `{"type": "enabled", "budget_tokens": N}`. `N` must be at least 1,024 and less than `max_tokens` or `max_completion_tokens`, whichever you set.

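The OpenAI SDK has no `thinking` parameter, so the following Claude Sonnet 4.6 example sends it as an extra field in the request body. Each snippet reuses the client and imports from the [quick start example](https://platform.claude.com/docs/en/cli-sdks-libraries/libraries/openai-sdk#quick-start-example).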

<CodeGroup exclude="shell, php">
  ```python Python
  response = client.chat.completions.create(
      model="claude-sonnet-4-6",
      messages=[{"role": "user", "content": "Who are you?"}],
      extra_body={"thinking": {"type": "enabled", "budget_tokens": 2000}},
  )
  ```

  ```typescript TypeScript
  const response = await openai.chat.completions.create({
    messages: [{ role: "user", content: "Who are you?" }],
    model: "claude-sonnet-4-6",
    // @ts-expect-error: thinking is not part of the OpenAI SDK request types
    thinking: { type: "enabled", budget_tokens: 2000 }
  });
  ```

  ```csharp C#
  // The .NET SDK has no parameter for extra body fields, so this example
  // sends the thinking parameter with the SDK's documented protocol method
  // (a raw JSON request body).
  BinaryData input = BinaryData.FromString("""
      {
        "model": "claude-sonnet-4-6",
        "messages": [{ "role": "user", "content": "Who are you?" }],
        "thinking": { "type": "enabled", "budget_tokens": 2000 }
      }
      """);

  using BinaryContent content = BinaryContent.Create(input);
  ClientResult result = chatClient.CompleteChat(content);
  ```

  ```go Go
  response, err := client.Chat.Completions.New(
  	context.Background(),
  	openai.ChatCompletionNewParams{
  		Model: "claude-sonnet-4-6",
  		Messages: []openai.ChatCompletionMessageParamUnion{
  			openai.UserMessage("Who are you?"),
  		},
  	},
  	option.WithJSONSet("thinking", map[string]any{"type": "enabled", "budget_tokens": 2000}),
  )
  if err != nil {
  	panic(err)
  }

  fmt.Println(response.Choices[0].Message.Content)
  ```

  ```java Java
  // Also import com.openai.core.JsonValue and java.util.Map
  ChatCompletionCreateParams params = ChatCompletionCreateParams.builder()
      .model("claude-sonnet-4-6")
      .addUserMessage("Who are you?")
      .putAdditionalBodyProperty("thinking",
          JsonValue.from(Map.of("type", "enabled", "budget_tokens", 2000)))
      .build();

  ChatCompletion completion = client.chat().completions().create(params);
  ```

  <CodeGroupItem language="PHP">
    OpenAI has no official PHP SDK. To use Claude from PHP, use the Anthropic [PHP SDK](https://platform.claude.com/docs/en/cli-sdks-libraries/sdks/php) instead.
  </CodeGroupItem>

  ```ruby Ruby
  response = openai.chat.completions.create(
    model: "claude-sonnet-4-6",
    messages: [{role: "user", content: "Who are you?"}],
    request_options: {extra_body: {thinking: {type: "enabled", budget_tokens: 2000}}}
  )
  ```
</CodeGroup>

Thinking works differently in the compatibility layer than in the native Claude API:

* The response doesn’t include Claude’s thinking. The native Claude API can return [summarized thinking](https://platform.claude.com/docs/en/build-with-claude/thinking/reference/blocks#summaries).
* Setting `thinking` to `{"type": "adaptive"}` returns a 400 error.
* On [models that reject `enabled`](https://platform.claude.com/docs/en/build-with-claude/thinking/reference/configuration#thinking-types-by-model) in the native Claude API, the compatibility layer converts `enabled` to adaptive thinking. On those models, `budget_tokens` is required but has no effect.
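
If you switch between models, you can build the extra field in one place and check the budget limits before sending the request. This is a minimal sketch. The `thinking_extra_body` helper and its `thinking_on_by_default` flag are hypothetical, and the caller sets the flag for Claude 5 and later models and Claude Mythos Preview.

```python
MIN_BUDGET_TOKENS = 1024


def thinking_extra_body(thinking_on_by_default, budget_tokens, max_tokens):
    """Hypothetical helper: build the extra request fields for thinking."""
    if thinking_on_by_default:
        return {}  # Omit the thinking field entirely.
    if budget_tokens < MIN_BUDGET_TOKENS:
        raise ValueError("budget_tokens must be at least 1,024")
    if budget_tokens >= max_tokens:
        raise ValueError("budget_tokens must be less than the output token limit")
    return {"thinking": {"type": "enabled", "budget_tokens": budget_tokens}}


# Example values for a model that needs thinking enabled explicitly.
extra_body = thinking_extra_body(False, budget_tokens=2000, max_tokens=4000)
```

Pass the result as `extra_body`, and send the same limit as `max_tokens` or `max_completion_tokens`.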

## Rate limits

Rate limits follow Anthropic’s [standard limits](https://platform.claude.com/docs/en/api/rate-limits) for the `/v1/messages` endpoint.
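
If you handle rate limit errors yourself instead of relying on the SDK's built-in retries, one option is to honor the `retry-after` header and fall back to capped exponential backoff. The `retry_delay` helper and its `base` and `cap` values are assumptions for illustration.

```python
def retry_delay(headers, attempt, base=1.0, cap=60.0):
    """Hypothetical helper: seconds to wait before retry number `attempt` (0-based)."""
    value = headers.get("retry-after")
    if value is not None:
        try:
            # Assumption: the header holds a number of seconds.
            return max(0.0, float(value))
        except ValueError:
            pass  # Not numeric, so use the backoff schedule instead.
    return min(cap, base * 2**attempt)


print(retry_delay({"retry-after": "7"}, attempt=0))  # 7.0
print(retry_delay({}, attempt=3))  # 8.0
```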

## Detailed OpenAI-compatible API support

### Request fields

#### Simple fields

| Field | Support status |
| ----- | ----- |
| `model` | Use Claude model names |
| `max_tokens` | Fully supported |
| `max_completion_tokens` | Fully supported |
| `stream` | Fully supported |
| `stream_options` | Fully supported |
| `top_p` | Passed through to the model. Claude 4.7 and later models and Claude Mythos Preview return a 400 error for any value other than `0.99`, the default, so omit it. A request that sets both `temperature` and `top_p` also returns a 400 error. See [Using the Messages API](https://platform.claude.com/docs/en/build-with-claude/working-with-messages). |
| `parallel_tool_calls` | Fully supported |
| `tool_choice` | Supported with limits. On [some models](https://platform.claude.com/docs/en/agents-and-tools/tool-use/define-tools#forcing-tool-use), forcing a tool call with `"required"` or a named function returns a 400 error. Use `"auto"` on those models. |
| `stop` | All non-whitespace stop sequences work |
| `temperature` | Between 0 and 1 (inclusive). Values greater than 1 are capped at 1. On Claude 4.7 and later models and Claude Mythos Preview, any value below 1 returns a 400 error, so omit it. See [Using the Messages API](https://platform.claude.com/docs/en/build-with-claude/working-with-messages). |
| `n` | Must be exactly 1. Any other value returns a 400 error. |
| `response_format` | Supported with limits. Only `json_schema` with `strict: true` is accepted, and the structured outputs [JSON Schema limitations](https://platform.claude.com/docs/en/build-with-claude/structured-outputs/schema-rules#json-schema-limitations) apply. Any other value, including `json_object` and `text`, returns a 400 error. |
| `response_format.json_schema.description` | Ignored. Put the text in a `description` inside `schema` instead. |
| `logprobs` | Ignored |
| `metadata` | Ignored |
| `prediction` | Ignored |
| `presence_penalty` | Ignored |
| `frequency_penalty` | Ignored |
| `seed` | Ignored |
| `service_tier` | Ignored |
| `audio` | Ignored |
| `logit_bias` | Ignored |
| `store` | Ignored |
| `user` | Ignored |
| `modalities` | Ignored |
| `top_logprobs` | Ignored |
| `reasoning_effort` | Ignored |
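
When you port existing requests, a local check against this table can separate fields that return a 400 error from fields that are silently ignored. The following sketch covers only some of the rules. The `check_request` helper is hypothetical, and its `fixed_sampling` flag stands for Claude 4.7 and later models and Claude Mythos Preview.

```python
IGNORED_FIELDS = {
    "logprobs", "metadata", "prediction", "presence_penalty", "frequency_penalty",
    "seed", "service_tier", "audio", "logit_bias", "store", "user",
    "modalities", "top_logprobs", "reasoning_effort",
}


def check_request(params, fixed_sampling):
    """Hypothetical helper: return (likely 400 errors, ignored field names)."""
    errors = []
    if params.get("n", 1) != 1:
        errors.append("n must be 1")
    if "temperature" in params and "top_p" in params:
        errors.append("set temperature or top_p, not both")
    if fixed_sampling:
        if params.get("temperature", 1) < 1:
            errors.append("omit temperature")
        if params.get("top_p", 0.99) != 0.99:
            errors.append("omit top_p")
    response_format = params.get("response_format")
    if response_format is not None:
        strict = response_format.get("json_schema", {}).get("strict")
        if response_format.get("type") != "json_schema" or strict is not True:
            errors.append("response_format must be json_schema with strict: true")
    return errors, sorted(IGNORED_FIELDS.intersection(params))


errors, ignored = check_request({"temperature": 0.2, "seed": 7}, fixed_sampling=True)
print(errors, ignored)  # ['omit temperature'] ['seed']
```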

#### `tools` / `functions` fields

<Accordion title="Show fields">
  <Tabs>
    <Tab title="Tools">
      `tools[n].function` fields

      | Field | Support status |
      | ----- | ----- |
      | `name` | Fully supported |
      | `description` | Fully supported |
      | `parameters` | Fully supported |
      | `strict` | Ignored. Use [structured outputs](https://platform.claude.com/docs/en/build-with-claude/structured-outputs) with the native Claude API for strict schema validation. |
    </Tab>

    <Tab title="Functions">
      `functions[n]` fields

      <Info>
        OpenAI has deprecated the `functions` field and recommends using `tools` instead.
      </Info>

      | Field | Support status |
      | ----- | ----- |
      | `name` | Fully supported |
      | `description` | Fully supported |
      | `parameters` | Fully supported |
      | `strict` | Ignored. Use [structured outputs](https://platform.claude.com/docs/en/build-with-claude/structured-outputs) with the native Claude API for strict schema validation. |
    </Tab>
  </Tabs>
</Accordion>
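
Because `strict` is ignored, consider validating tool call arguments before you run the tool. This minimal sketch checks only top-level required and unexpected keys, so a full JSON Schema validator is a better fit for real schemas. The `parse_tool_arguments` helper and the weather parameters are hypothetical.

```python
import json

# Hypothetical `parameters` schema for a weather tool.
WEATHER_PARAMETERS = {
    "type": "object",
    "properties": {"city": {"type": "string"}, "unit": {"type": "string"}},
    "required": ["city"],
    "additionalProperties": False,
}


def parse_tool_arguments(arguments, parameters):
    """Hypothetical helper: parse a JSON argument string and check its keys."""
    args = json.loads(arguments)
    if not isinstance(args, dict):
        raise ValueError("arguments must be a JSON object")
    missing = [key for key in parameters.get("required", []) if key not in args]
    if missing:
        raise ValueError(f"missing required keys: {missing}")
    if parameters.get("additionalProperties") is False:
        unexpected = sorted(set(args) - set(parameters.get("properties", {})))
        if unexpected:
            raise ValueError(f"unexpected keys: {unexpected}")
    return args


print(parse_tool_arguments('{"city": "Paris"}', WEATHER_PARAMETERS))  # {'city': 'Paris'}
```

In the Python SDK, the argument string for each call is in `tool_call.function.arguments`.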

#### `messages` array fields

<Accordion title="Show fields">
  <Tabs>
    <Tab title="Developer role">
      Fields for `messages[n].role == "developer"`

      <Info>
        Developer messages are hoisted to the beginning of the conversation as part of the top-level `system` field.
      </Info>

      | Field | Support status |
      | ----- | ----- |
      | `content` | Fully supported, but hoisted |
      | `name` | Ignored |
    </Tab>

    <Tab title="System role">
      Fields for `messages[n].role == "system"`

      <Info>
        System messages are hoisted to the beginning of the conversation as part of the top-level `system` field.
      </Info>

      | Field | Support status |
      | ----- | ----- |
      | `content` | Fully supported, but hoisted |
      | `name` | Ignored |
    </Tab>

    <Tab title="User role">
      Fields for `messages[n].role == "user"`

      | Field | Variant | Sub-field | Support status |
      | ----- | ----- | ----- | ----- |
      | `content` | `string` |  | Fully supported |
      |  | `array`, `type == "text"` |  | Fully supported |
      |  | `array`, `type == "image_url"` | `url` | Fully supported |
      |  |  | `detail` | Ignored |
      |  | `array`, `type == "input_audio"` |  | Returns a 400 error |
      |  | `array`, `type == "file"` |  | Returns a 400 error |
      | `name` |  |  | Ignored |
    </Tab>

    <Tab title="Assistant role">
      Fields for `messages[n].role == "assistant"`

      | Field | Variant | Support status |
      | ----- | ----- | ----- |
      | `content` | `string` | Fully supported |
      |  | `array`, `type == "text"` | Fully supported |
      |  | `array`, `type == "refusal"` | Ignored |
      | `tool_calls` |  | Fully supported |
      | `function_call` |  | Fully supported |
      | `audio` |  | Ignored |
      | `refusal` |  | Ignored |
    </Tab>

    <Tab title="Tool role">
      Fields for `messages[n].role == "tool"`

      | Field | Variant | Support status |
      | ----- | ----- | ----- |
      | `content` | `string` | Fully supported |
      |  | `array`, `type == "text"` | Fully supported |
      | `tool_call_id` |  | Fully supported |
      | `name` |  | Ignored |
    </Tab>

    <Tab title="Function role">
      Fields for `messages[n].role == "function"`

      | Field | Variant | Support status |
      | ----- | ----- | ----- |
      | `content` | `string` | Fully supported |
      | `name` |  | Required, but the value is ignored |
    </Tab>
  </Tabs>
</Accordion>
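
User messages can mix content parts, and a single `input_audio` or `file` part causes a 400 error. The following sketch locates those parts before a request is sent. The `find_unsupported_parts` helper, the image URL, and the empty audio payload are placeholders.

```python
UNSUPPORTED_PART_TYPES = {"input_audio", "file"}


def find_unsupported_parts(messages):
    """Hypothetical helper: return (message index, part index, type) tuples."""
    found = []
    for message_index, message in enumerate(messages):
        content = message.get("content")
        if message["role"] != "user" or not isinstance(content, list):
            continue  # Only array content in user messages is checked.
        for part_index, part in enumerate(content):
            if part.get("type") in UNSUPPORTED_PART_TYPES:
                found.append((message_index, part_index, part["type"]))
    return found


messages = [
    {
        "role": "user",
        "content": [
            {"type": "text", "text": "Describe this image."},
            # Placeholder URL. A `detail` value would be ignored.
            {"type": "image_url", "image_url": {"url": "https://example.com/cat.png"}},
            {"type": "input_audio", "input_audio": {"data": "", "format": "wav"}},
        ],
    }
]
print(find_unsupported_parts(messages))  # [(0, 2, 'input_audio')]
```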

### Response fields

| Field | Support status |
| ----- | ----- |
| `id` | Fully supported |
| `choices[]` | Always has a length of 1 |
| `choices[].finish_reason` | Fully supported |
| `choices[].index` | Fully supported |
| `choices[].message.role` | Fully supported |
| `choices[].message.content` | Fully supported |
| `choices[].message.tool_calls` | Fully supported |
| `object` | Fully supported |
| `created` | Fully supported |
| `model` | Fully supported |
| `usage.completion_tokens` | Fully supported |
| `usage.prompt_tokens` | Fully supported |
| `usage.total_tokens` | Fully supported |
| `usage.completion_tokens_details` | Always empty |
| `usage.prompt_tokens_details` | Always empty |
| `choices[].message.refusal` | Always empty |
| `choices[].message.audio` | Always empty |
| `logprobs` | Always empty |
| `service_tier` | Always empty |
| `system_fingerprint` | Always empty |
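
Code written for OpenAI sometimes reads nested values from fields that are always empty here, such as `usage.completion_tokens_details`. This sketch reads them defensively. It takes the response as a plain dictionary. The `usage_record` helper and the sample numbers are hypothetical.

```python
def usage_record(response):
    """Hypothetical helper: collect usage data from a response dictionary."""
    usage = response["usage"]
    # The details field is always empty here.
    details = usage.get("completion_tokens_details") or {}
    return {
        "finish_reason": response["choices"][0]["finish_reason"],  # always one choice
        "prompt_tokens": usage["prompt_tokens"],
        "completion_tokens": usage["completion_tokens"],
        "reasoning_tokens": details.get("reasoning_tokens"),
    }


# Sample values for illustration only.
sample = {
    "choices": [{"finish_reason": "stop"}],
    "usage": {
        "prompt_tokens": 12,
        "completion_tokens": 30,
        "total_tokens": 42,
        "completion_tokens_details": None,
    },
}
record = usage_record(sample)
```

In the Python SDK, `response.model_dump()` converts a response object to a dictionary.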

### Error message compatibility

The compatibility layer returns errors in the same format as the OpenAI API, but the detailed error messages differ. Use the error messages only for logging and debugging.
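
One way to follow this guidance is to branch on the HTTP status code and only log the message text. This sketch assumes the error has `status_code` and `message` attributes, as `openai.APIStatusError` does in the Python SDK. The `next_action` helper and its status mapping are assumptions for illustration.

```python
import logging

logger = logging.getLogger(__name__)


def next_action(error):
    """Hypothetical helper: choose an action from the status code alone."""
    # The message is logged but never used to make a decision.
    logger.warning("status=%s message=%s", error.status_code, error.message)
    if error.status_code == 429 or error.status_code >= 500:
        return "retry"
    if error.status_code in (401, 403):
        return "check credentials"
    return "fix request"
```

Call it from an `except openai.APIStatusError as error:` block around your request.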

### Header compatibility

If your code reads or sets headers directly, use the following table to check how the Claude API handles OpenAI’s headers.

| Header | Support status |
| ----- | ----- |
| `x-ratelimit-limit-requests` | Not returned. The request limit is in `x-ratelimit-requests`. |
| `x-ratelimit-limit-tokens` | Not returned. The token limit is in `x-ratelimit-tokens`. |
| `x-ratelimit-remaining-requests` | Fully supported |
| `x-ratelimit-remaining-tokens` | Fully supported |
| `x-ratelimit-reset-requests` | Fully supported |
| `x-ratelimit-reset-tokens` | Fully supported |
| `retry-after` | Fully supported |
| `x-request-id` | Fully supported. Carries the Claude API [request ID](https://platform.claude.com/docs/en/api/errors#request-id) in place of the `request-id` header. |
| `openai-version` | Not returned |
| `openai-processing-ms` | Not returned |
| `authorization` | Fully supported |
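
If the same code talks to both APIs, it can try the OpenAI limit header first and fall back to the name the Claude API uses. The `header_info` helper and the sample values in this sketch are hypothetical.

```python
def header_info(headers):
    """Hypothetical helper: read limits and the request ID from response headers."""

    def first(*names):
        # Return the value of the first header that is present, or None.
        return next((headers[name] for name in names if name in headers), None)

    return {
        "request_limit": first("x-ratelimit-limit-requests", "x-ratelimit-requests"),
        "token_limit": first("x-ratelimit-limit-tokens", "x-ratelimit-tokens"),
        "remaining_requests": first("x-ratelimit-remaining-requests"),
        "request_id": first("x-request-id"),
    }


# Sample values for illustration only.
info = header_info({"x-ratelimit-requests": "50", "x-request-id": "example-id"})
```

In the Python SDK, `client.chat.completions.with_raw_response.create(...)` returns an object whose `headers` attribute you can pass to this helper.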

## Availability

OpenAI SDK compatibility is available on every model.

### API support

#### Claude API

| API | Status | Models |
| ----- | ----- | ----- |
| [Messages API](https://platform.claude.com/docs/en/build-with-claude/working-with-messages) | Available | [All models](https://platform.claude.com/docs/en/models/overview) |
